# Claude Agent SDK V2 Examples

Examples for the **V2 Session API** (`unstable_v2_*`).

## V1 vs V2

| V1: `query()` | V2: Session API |
|---------------|-----------------|
| One async generator yields all messages | Separate `send()` and `stream()` calls per turn |
| Single-prompt flow | Multi-turn conversations |
| `for await (const msg of query({ prompt }))` | `await session.send(text)`, then `for await (const msg of session.stream())` |
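
The difference in call shape can be sketched without the SDK. `Msg`, `mockQuery`, `MockSession`, `runV1`, and `runV2` are hypothetical stand-ins that only mimic the control flow in the table. They are not the SDK's types or implementation, and the sketch assumes `stream()` ends once the current turn is answered.

```typescript
// Hypothetical message shape, for illustration only.
type Msg = { type: 'assistant'; text: string };

// V1 shape (mock): one call takes the prompt and yields every message.
async function* mockQuery({ prompt }: { prompt: string }): AsyncGenerator<Msg> {
  yield { type: 'assistant', text: `reply to: ${prompt}` };
}

// V2 shape (mock): sending and reading are separate steps on a stateful object.
class MockSession {
  private history: string[] = [];
  private pending: string[] = [];

  // Queue a user message without producing output yet.
  async send(message: string): Promise<void> {
    this.pending.push(message);
  }

  // Assumption: the stream ends after replying to the queued messages.
  async *stream(): AsyncGenerator<Msg> {
    for (const message of this.pending.splice(0)) {
      this.history.push(message);
      yield { type: 'assistant', text: `turn ${this.history.length}: ${message}` };
    }
  }
}

async function runV1(): Promise<string[]> {
  const replies: string[] = [];
  for await (const msg of mockQuery({ prompt: 'Hello!' })) replies.push(msg.text);
  return replies;
}

async function runV2(): Promise<string[]> {
  const session = new MockSession();
  const replies: string[] = [];
  // Each turn is one send() followed by one pass over stream().
  for (const text of ['Hello!', 'Follow-up']) {
    await session.send(text);
    for await (const msg of session.stream()) replies.push(msg.text);
  }
  return replies;
}

runV1().then((r) => console.log(r.join(' | '))); // reply to: Hello!
runV2().then((r) => console.log(r.join(' | '))); // turn 1: Hello! | turn 2: Follow-up
```

Because control returns to the caller between `stream()` and the next `send()`, the next prompt can depend on the previous reply.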

## Quick Start

```bash
npm install
npx tsx v2-examples.ts basic       # Basic session
npx tsx v2-examples.ts multi-turn  # Multi-turn conversation
npx tsx v2-examples.ts one-shot    # unstable_v2_prompt()
npx tsx v2-examples.ts resume      # Session persistence
```

## API

```typescript
// Create session (auto-closes with await using)
await using session = unstable_v2_createSession({ model: 'sonnet' });
await session.send('Hello!');
for await (const msg of session.stream()) { /* ... */ }

// Resume session
await using session = unstable_v2_resumeSession(sessionId, { model: 'sonnet' });

// One-shot (returns result directly)
const result = await unstable_v2_prompt('Question?', { model: 'sonnet' });
```
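
The create, close, and resume lifecycle can be sketched with an in-memory mock. `store`, `MockSession`, its `id` and `close()` members, `mockCreateSession`, `mockResumeSession`, `withSession`, and `ask` are all hypothetical, and the sketch makes no claim about how the SDK persists sessions. It uses `try`/`finally` in place of `await using` to make the cleanup step visible.

```typescript
// Hypothetical persistence layer: session ID -> messages received so far.
const store = new Map<string, string[]>();

// Hypothetical session handle, not the SDK's type.
class MockSession {
  readonly id: string;
  closed = false;

  constructor(id: string) {
    this.id = id;
  }

  async send(message: string): Promise<void> {
    if (this.closed) throw new Error('session is closed');
    store.get(this.id)!.push(message);
  }

  // Report how much history this session ID has accumulated.
  async *stream(): AsyncGenerator<string> {
    yield `seen ${store.get(this.id)!.length} message(s)`;
  }

  // Closes the handle only; the stored history is kept.
  async close(): Promise<void> {
    this.closed = true;
  }
}

function mockCreateSession(): MockSession {
  const id = `session-${store.size + 1}`;
  store.set(id, []);
  return new MockSession(id);
}

function mockResumeSession(id: string): MockSession {
  if (!store.has(id)) throw new Error(`unknown session: ${id}`);
  return new MockSession(id);
}

// Close the session whether `fn` resolves or throws, much as `await using` would.
async function withSession<T>(session: MockSession, fn: (s: MockSession) => Promise<T>): Promise<T> {
  try {
    return await fn(session);
  } finally {
    await session.close();
  }
}

// One turn: send a message and return the last streamed reply.
async function ask(session: MockSession, message: string): Promise<string> {
  await session.send(message);
  let last = '';
  for await (const reply of session.stream()) last = reply;
  return last;
}

async function demo(): Promise<string[]> {
  const first = mockCreateSession();
  const before = await withSession(first, (s) => ask(s, 'Hello!'));
  const after = await withSession(mockResumeSession(first.id), (s) => ask(s, 'Still there?'));
  return [before, after];
}

demo().then((r) => console.log(r.join(' | '))); // seen 1 message(s) | seen 2 message(s)
```

In this model only the ID has to outlive the first handle, so that is the value to save between runs.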
